---
title: Claude Opus 5.5
url: https://platform.claude.com/docs/en/models/opus-5-5/overview
description: "Claude Opus 5.5 reference: lifecycle status, model IDs on every platform, context window, output limits, pricing, and migration resources. Claude Opus 5.5 is a legacy model; Claude Opus 5.6 is the current Opus model."
---

**Legacy.** Released September 22, 2026.

Claude Opus 5.5 is still available, but consider migrating to Claude Opus 5.6. [See Claude Opus 5.6](https://platform.claude.com/docs/en/models/opus-5-6/overview) · [Migrate to Claude Opus 5.6](https://platform.claude.com/docs/en/models/opus-5-6/migration-guide#migrating-from-claude-opus-5-5)

Model ID: `claude-opus-5-5`

Context window: 1M tokens · Max output: 128K tokens · Input pricing: $4 / MTok · Output pricing: $20 / MTok

[Announcement](https://www.anthropic.com/claude-opus-5-5)

## How it compares to the current lineup

| Model | Context | Max output | Price / MTok | Thinking | Default effort | Knowledge cutoff |
| :---- | :---- | :---- | :---- | :---- | :---- | :---- |
| [Claude Fable 5.2](https://platform.claude.com/docs/en/models/fable-5-2/overview) | 1M | 128K | $8 / $40 | Adaptive (always on) | `high` | Jun 2026 |
| [Claude Opus 5.6](https://platform.claude.com/docs/en/models/opus-5-6/overview) | 1M | 128K | $4 / $20 | Adaptive (always on) | `medium` | Oct 2026 |
| **Claude Opus 5.5** (this model) | 1M | 128K | $4 / $20 | Adaptive (always on) | `medium` | Jun 2026 |
| [Claude Sonnet 5.6](https://platform.claude.com/docs/en/models/sonnet-5-6/overview) | 1M | 128K | $2 / $10 | Adaptive (always on) | `medium` | Oct 2026 |
| [Claude Haiku 5.5](https://platform.claude.com/docs/en/models/haiku-5-5/overview) | 1M | 128K | From $0.10 / $0.50 | Adaptive | `medium` | Jun 2026 |

* **Context:** 1M tokens is roughly 555k words or 2.5M Unicode characters on the current tokenizer (introduced with Claude Opus 4.7). Models that use the earlier tokenizer fit about 750k words in 1M tokens, or roughly 150k words in 200k tokens.
* **Max output:** Synchronous Messages API limit. On the Message Batches API, Claude Opus 5.5, Claude Opus 5, Claude Sonnet 5.5, Claude Sonnet 5, Claude Haiku 5.5, Claude Opus 4.8, Claude Opus 4.7, Claude Opus 4.6, and Claude Sonnet 4.6 support up to 300K output tokens with the `output-300k-2026-03-24` beta header.
* **Price / MTok:** Input / output, base price per million tokens. Batch API requests are 50% off. Prompt caching reads cost 10% of the base input price, with two exceptions: 5% on Claude Opus 5.6, Claude Opus 5.5, Claude Sonnet 5.6, and Claude Sonnet 5.5; and 2.5% on Claude Fable 5.2, Claude Mythos 5.2, Claude Fable 5.1, and Claude Mythos 5.1. See [Pricing](https://platform.claude.com/docs/en/about-claude/pricing) for the full list.
* **Thinking:** Adaptive thinking lets the model decide how much to think, steered by effort. Extended thinking is the manual `budget_tokens` mode on earlier models.
* **Default effort:** The effort parameter’s default on the Claude API. Models without a value don’t support the parameter.
* **Knowledge cutoff:** The reliable knowledge cutoff, meaning the date through which the model’s knowledge is most extensive and reliable.
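
The word-to-token ratios in the Context note give a rough way to size a prompt before sending it. This is a minimal sketch: the function names are hypothetical, and it assumes that 128K means 128,000 tokens and that tokens reserved for output count against the 1M window.

```python
# Approximate words per 1M tokens, from the Context note. Real counts vary by text.
WORDS_PER_MTOK = {"current": 555_000, "earlier": 750_000}
CONTEXT_TOKENS = 1_000_000


def estimate_tokens(words: int, tokenizer: str = "current") -> int:
    """Hypothetical helper: convert a word count to an approximate token count."""
    return round(words * 1_000_000 / WORDS_PER_MTOK[tokenizer])


def fits_in_context(words: int, reserved_output: int = 128_000) -> bool:
    """Hypothetical helper. Assumption: reserved output shares the context window."""
    return estimate_tokens(words) + reserved_output <= CONTEXT_TOKENS


# The same 150k-word text needs more tokens on the current tokenizer.
print(estimate_tokens(150_000, "earlier"))  # 200000
print(estimate_tokens(150_000, "current"))  # 270270
print(fits_in_context(500_000))             # False
```

Because these ratios are averages, treat the result as a first pass rather than an exact count.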

## Specifications

### Model IDs

| Platform | Model ID |
| :---- | :---- |
| Claude API | `claude-opus-5-5` |
| [Amazon Bedrock](https://platform.claude.com/docs/en/build-with-claude/claude-in-amazon-bedrock) | `anthropic.claude-opus-5-5` |
| [Amazon Bedrock (bedrock-runtime)](https://platform.claude.com/docs/en/build-with-claude/claude-on-amazon-bedrock-legacy) | `global.anthropic.claude-opus-5-5` |
| [Claude Models on Google Cloud (Google managed)](https://platform.claude.com/docs/en/build-with-claude/claude-models-on-google-cloud/google-managed) | `claude-opus-5-5` |
| [Microsoft Foundry](https://platform.claude.com/docs/en/build-with-claude/claude-in-microsoft-foundry) | `claude-opus-5-5` |
| [Claude Platform on AWS](https://platform.claude.com/docs/en/build-with-claude/claude-platform-on-aws) | `claude-opus-5-5` |
| [Claude Models on Google Cloud (Anthropic managed)](https://platform.claude.com/docs/en/build-with-claude/claude-models-on-google-cloud/anthropic-managed) | `claude-opus-5-5` |
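
Only the two Amazon Bedrock entries add a prefix to the base ID. If your application targets several platforms, one way to keep the IDs in one place is a small lookup like this sketch. The platform keys and `model_id` are hypothetical names, not SDK identifiers.

```python
BASE_ID = "claude-opus-5-5"

# Hypothetical platform keys; the prefixes come from the Model IDs table.
PREFIXES = {
    "claude-api": "",
    "bedrock": "anthropic.",
    "bedrock-runtime": "global.anthropic.",
    "google-cloud-google-managed": "",
    "microsoft-foundry": "",
    "claude-platform-on-aws": "",
    "google-cloud-anthropic-managed": "",
}


def model_id(platform: str) -> str:
    """Return the Claude Opus 5.5 model ID for a platform key."""
    if platform not in PREFIXES:
        # Fail early instead of sending an ID the platform might reject.
        raise ValueError(f"unknown platform: {platform}")
    return PREFIXES[platform] + BASE_ID


print(model_id("bedrock-runtime"))  # global.anthropic.claude-opus-5-5
```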

### Pricing

| Feature | Value |
| :---- | :---- |
| Input | $4 / MTok |
| Output | $20 / MTok |
| [5m cache write](https://platform.claude.com/docs/en/build-with-claude/prompt-caching) | $5 / MTok |
| [1h cache write](https://platform.claude.com/docs/en/build-with-claude/prompt-caching) | $8 / MTok |
| [Cache read](https://platform.claude.com/docs/en/build-with-claude/prompt-caching) | $0.20 / MTok |
| [Batch API](https://platform.claude.com/docs/en/build-with-claude/batch-processing) | 50% discount on input and output |

[Full price list](https://platform.claude.com/docs/en/about-claude/pricing)
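
The rates in the pricing table can be combined into a per-request estimate. This sketch uses a hypothetical `estimate_cost` helper and made-up token counts.

```python
from decimal import Decimal

# USD per million tokens, from the pricing table.
RATES = {
    "input": Decimal("4"),
    "output": Decimal("20"),
    "cache_write_5m": Decimal("5"),
    "cache_write_1h": Decimal("8"),
    "cache_read": Decimal("0.20"),
}


def estimate_cost(**tokens: int) -> Decimal:
    """Hypothetical helper: sum the cost of token counts keyed by rate name."""
    total = Decimal(0)
    for kind, count in tokens.items():
        rate = RATES[kind]
        total += rate * count / 1_000_000
    return total


# A 210k-token prompt, first uncached, then with 200k tokens read from cache.
uncached = estimate_cost(input=210_000, output=5_000)
cached = estimate_cost(cache_read=200_000, input=10_000, output=5_000)
print(f"${uncached:.2f} vs ${cached:.2f}")  # $0.94 vs $0.18
```

At these rates, each cache read saves $3.80 / MTok over regular input. A 5m cache write costs $1 / MTok more than regular input, so one read recovers it; a 1h cache write costs $4 / MTok more, so it takes two.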

### Capabilities

| Feature | Value |
| :---- | :---- |
| [Context window](https://platform.claude.com/docs/en/build-with-claude/context-windows) | 1M tokens |
| Max output | 128K tokens |
| [Max output (Batch API, beta)](https://platform.claude.com/docs/en/build-with-claude/batch-processing#extended-output-beta) | 300K tokens |
| [Thinking](https://platform.claude.com/docs/en/build-with-claude/thinking) | Adaptive (always on) |
| [Default effort](https://platform.claude.com/docs/en/build-with-claude/effort) | `medium` |
| Input → output | Text and images → text |
| Reliable knowledge cutoff | Jun 2026 |
| Training data cutoff | Jun 2026 |
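
The two output limits depend on the API you call and whether you opt in to the beta. The following sketch shows one way to pick the extra header. It assumes 128K and 300K mean 128,000 and 300,000 tokens, that batch requests without the beta keep the 128K limit, and that beta values are sent in an `anthropic-beta` HTTP header. The `output_headers` name is hypothetical.

```python
# Assumption: K means 1,000 tokens in both limits.
STANDARD_MAX = 128_000
BATCH_BETA_MAX = 300_000
EXTENDED_OUTPUT_BETA = "output-300k-2026-03-24"


def output_headers(max_tokens: int, batch: bool = False) -> dict[str, str]:
    """Hypothetical helper: return extra headers needed for this output size."""
    if max_tokens <= STANDARD_MAX:
        # Within the standard limit, so no beta opt-in is needed.
        return {}
    if batch and max_tokens <= BATCH_BETA_MAX:
        # Assumption: beta values go in the anthropic-beta header.
        return {"anthropic-beta": EXTENDED_OUTPUT_BETA}
    limit = BATCH_BETA_MAX if batch else STANDARD_MAX
    raise ValueError(f"max_tokens {max_tokens} exceeds the limit of {limit}")


print(output_headers(64_000))               # {}
print(output_headers(250_000, batch=True))  # {'anthropic-beta': 'output-300k-2026-03-24'}
```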

### Availability

| Feature | Value |
| :---- | :---- |
| [Status](https://platform.claude.com/docs/en/about-claude/model-deprecations) | Active (legacy) |
| Released | September 22, 2026 |
| Retirement | Not sooner than September 22, 2027 |
| Platforms | Claude API, [Amazon Bedrock](https://platform.claude.com/docs/en/build-with-claude/claude-in-amazon-bedrock), [Amazon Bedrock (bedrock-runtime)](https://platform.claude.com/docs/en/build-with-claude/claude-on-amazon-bedrock-legacy), [Claude Models on Google Cloud (Google managed)](https://platform.claude.com/docs/en/build-with-claude/claude-models-on-google-cloud/google-managed), [Microsoft Foundry](https://platform.claude.com/docs/en/build-with-claude/claude-in-microsoft-foundry), [Claude Platform on AWS](https://platform.claude.com/docs/en/build-with-claude/claude-platform-on-aws), [Claude Models on Google Cloud (Anthropic managed)](https://platform.claude.com/docs/en/build-with-claude/claude-models-on-google-cloud/anthropic-managed) |

## Good to know

* Adaptive thinking is always on and can’t be turned off. Control thinking depth with the [effort parameter](https://platform.claude.com/docs/en/build-with-claude/effort).
* On the [Message Batches API](https://platform.claude.com/docs/en/build-with-claude/batch-processing#extended-output-beta), Claude Opus 5.5 supports up to 300K output tokens with the `output-300k-2026-03-24` beta header.
* The minimum cacheable prompt length is 512 tokens. See [Prompt caching](https://platform.claude.com/docs/en/build-with-claude/prompt-caching#cache-limitations).
* Query limits and capabilities programmatically with the [Models API](https://platform.claude.com/docs/en/api/models/list).
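
The effort, caching, and Models API notes can be sketched as raw HTTP requests. This page doesn't specify the wire format, so the base URL, endpoint paths, header names, `output_config.effort` field, `cache_control` block, and response shape are assumptions to confirm against the linked references. The helper names and the `ANTHROPIC_API_KEY` variable are illustrative.

```python
import json
import os
import urllib.request

BASE_URL = "https://api.anthropic.com/v1"  # Assumption: Claude API base URL.


def build_request(path, api_key, body=None):
    """Hypothetical helper: build a POST if a body is given, otherwise a GET."""
    # Assumption: header names.
    headers = {"x-api-key": api_key, "anthropic-version": "2026-10-21"}
    data = None
    if body is not None:
        headers["content-type"] = "application/json"
        data = json.dumps(body).encode("utf-8")
    return urllib.request.Request(BASE_URL + path, data=data, headers=headers)


def message_body(system, prompt, effort="medium"):
    """Hypothetical helper: thinking is always on, so only effort is set."""
    return {
        "model": "claude-opus-5-5",
        "max_tokens": 4096,
        "output_config": {"effort": effort},  # Assumption: effort field location.
        "system": [
            {
                "type": "text",
                "text": system,
                # Assumption: cache marker shape. Prompts under 512 tokens aren't cacheable.
                "cache_control": {"type": "ephemeral"},
            }
        ],
        "messages": [{"role": "user", "content": prompt}],
    }


def send(request):
    """Send a request and decode the JSON response."""
    with urllib.request.urlopen(request) as response:
        return json.load(response)


key = os.environ.get("ANTHROPIC_API_KEY")
if key:  # Only call the network when a key is configured.
    # Print this model's full Models API entry, whatever fields it contains.
    for model in send(build_request("/models", key))["data"]:
        if model["id"] == "claude-opus-5-5":
            print(model)

    body = message_body("You are a careful reviewer.", "Review this plan.", "high")
    reply = send(build_request("/messages", key, body))
    # Keep only text blocks; the response may also contain thinking blocks.
    print("".join(b["text"] for b in reply["content"] if b["type"] == "text"))
```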

## Resources

<CardGroup cols={3}>
  <Card title="Migrate to Claude Opus 5.6" icon="arrows-left-right" href="https://platform.claude.com/docs/en/models/opus-5-6/migration-guide#migrating-from-claude-opus-5-5">
    What changes when moving from Claude Opus 5.5 to Claude Opus 5.6.
  </Card>

  <Card title="Claude Opus 5.6" icon="arrow-right" href="https://platform.claude.com/docs/en/models/opus-5-6/overview">
    The current Opus model: overview, specs, and resources.
  </Card>

  <Card title="Prompting Claude Opus 5.5" icon="lightbulb" href="https://platform.claude.com/docs/en/build-with-claude/prompt-engineering/prompting-claude-opus-5-5">
    Behavioral differences and prompting patterns specific to Claude Opus 5.5.
  </Card>

  <Card title="Fast mode" icon="lightning" href="https://platform.claude.com/docs/en/build-with-claude/fast-mode">
    Faster output from Claude Opus 5.5 at premium pricing.
  </Card>
</CardGroup>

## Reference

<CardGroup cols={3}>
  <Card title="System prompt" icon="text" href="https://platform.claude.com/docs/en/release-notes/system-prompts/claude-opus-5-5">
    The system prompt Claude Opus 5.5 uses on claude.ai and the Claude apps.
  </Card>

  <Card title="System card" icon="file" href="https://www.anthropic.com/claude-opus-5-5-system-card">
    Safety evaluations and deployment decisions for Claude Opus 5.5.
  </Card>

  <Card title="Pricing" icon="coins" href="https://platform.claude.com/docs/en/about-claude/pricing">
    Full price list, including batch discounts and prompt caching rates.
  </Card>

  <Card title="Model IDs and versioning" icon="fingerprint" href="https://platform.claude.com/docs/en/about-claude/models/model-ids-and-versions">
    How model IDs, aliases, and pinned snapshots work.
  </Card>

  <Card title="Model deprecations" icon="clock" href="https://platform.claude.com/docs/en/about-claude/model-deprecations">
    Lifecycle status and retirement commitments for every Claude model.
  </Card>
</CardGroup>